# PagerDuty API — Endpoint Reference

Request setup, auth headers, the `pagerduty()` curl helper, and the REST-vs-Events-v2 split: see
SKILL.md, section Request setup. One detail not covered there: OAuth user tokens use
`Authorization: Bearer <token>` instead of `Token token=`; everything else is identical.

Official docs: `https://developer.pagerduty.com/api-reference/`.
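
The two `Authorization` formats differ only in the prefix. A minimal sketch of choosing between
them; `auth_header` and its `oauth` flag are hypothetical names used for illustration.

```python
def auth_header(token, oauth=False):
    """Return the Authorization header for a REST call (hypothetical helper)."""
    # OAuth user tokens use Bearer; other tokens use the "Token token=" form.
    value = f"Bearer {token}" if oauth else f"Token token={token}"
    return {"Authorization": value}
```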

## Table of contents

- [Incidents](#incidents)
- [Alerts](#alerts)
- [Log entries](#log-entries)
- [Services & integrations](#services--integrations)
- [Escalation policies](#escalation-policies)
- [Schedules & overrides](#schedules--overrides)
- [On-calls](#on-calls)
- [Users & contact methods](#users--contact-methods)
- [Teams](#teams)
- [Priorities, tags, maintenance windows](#priorities-tags-maintenance-windows)
- [Business services & status dashboard](#business-services--status-dashboard)
- [Analytics](#analytics)
- [Events API v2](#events-api-v2)
- [Cross-cutting notes](#cross-cutting-notes)

---

## Incidents

- **`GET /incidents`** — List. Params: `statuses[]` (`triggered`/`acknowledged`/`resolved`), `service_ids[]`, `team_ids[]`, `user_ids[]` (currently assigned), `urgencies[]` (`high`/`low`), `since`/`until` (ISO-8601), `date_range=all`, `sort_by` (`created_at`/`resolved_at`/`urgency` + `:asc`/`:desc`), `incident_key`, `include[]` (`acknowledgers`/`assignees`/`escalation_policies`/`services`/`teams`/`priorities`/`first_trigger_log_entries`/`conference_bridge`), `limit`, `offset`.
- **`GET /incidents/{id}`** — One incident. `{id}` is the alphanumeric ID (`Q...`), not `incident_number`.
- **`POST /incidents`** — Create. Body: `{"incident":{"type":"incident","title","urgency":"high","service":{"id","type":"service_reference"},"priority":{"id","type":"priority_reference"},"escalation_policy":{"id","type":"escalation_policy_reference"},"assignments":[{"assignee":{"id","type":"user_reference"}}],"body":{"type":"incident_body","details"},"incident_key"}}`. Requires `From:`.
- **`PUT /incidents/{id}`** — Update. Body: `{"incident":{"type":"incident_reference","status":"acknowledged"|"resolved","urgency","escalation_level":N,"assignments":[...],"priority":{...},"title","resolution"}}`. Requires `From:`.
- **`PUT /incidents`** — Bulk update. Body: `{"incidents":[{"id","type":"incident_reference","status",...},...]}`. Requires `From:`.
- **`POST /incidents/{id}/snooze`** — Body: `{"duration":<seconds>}`. Requires `From:`.
- **`PUT /incidents/{id}/merge`** — Body: `{"source_incidents":[{"id","type":"incident_reference"},...]}`. Merges sources into `{id}`.
- **`GET/POST /incidents/{id}/notes`** — Status update notes. POST body: `{"note":{"content":"..."}}`. Requires `From:`.
- **`POST /incidents/{id}/responder_requests`** — Add responders. Body: `{"requester_id","message","responder_request_targets":[{"responder_request_target":{"id","type":"user_reference"|"escalation_policy_reference"}}]}`. No GET — past requests show up as `responder_request_log_entry` in the incident's log entries.
- **`POST /incidents/{id}/status_updates`** — Send a status update to subscribers (if Status Dashboard is enabled). No GET — past updates appear as `status_update_log_entry` in the incident's log entries.
- **`GET /incidents/{id}/related_incidents`** — ML-grouped related incidents.
- **`GET /incidents/{id}/past_incidents`** — Past similar incidents.
- **`GET /incidents/count`** — Count matching incidents. Accepts the same filters as `GET /incidents`.
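
A minimal sketch of two common calls: listing incidents with repeated `[]` params, and
acknowledging one with the `From:` header. It assumes the REST base URL is
`https://api.pagerduty.com`; both function names are hypothetical, and the code only builds
requests without sending them.

```python
import json
import urllib.parse
import urllib.request

API = "https://api.pagerduty.com"  # assumed REST base URL


def list_incidents_url(statuses, service_ids=(), limit=25):
    """Build a GET /incidents URL (hypothetical helper)."""
    # Array params repeat the key once per value; urlencode percent-encodes the brackets.
    params = [("statuses[]", s) for s in statuses]
    params += [("service_ids[]", s) for s in service_ids]
    params.append(("limit", limit))
    return f"{API}/incidents?{urllib.parse.urlencode(params)}"


def acknowledge_request(incident_id, token, from_email):
    """Build (but do not send) a PUT /incidents/{id} acknowledge (hypothetical helper)."""
    body = {"incident": {"type": "incident_reference", "status": "acknowledged"}}
    return urllib.request.Request(
        f"{API}/incidents/{incident_id}",
        data=json.dumps(body).encode(),
        method="PUT",
        headers={
            "Authorization": f"Token token={token}",
            "Content-Type": "application/json",
            "From": from_email,  # required on this mutation
        },
    )
```

Pass the returned request to `urllib.request.urlopen` to send it.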

## Alerts

Alerts are the raw trigger events grouped under an incident.

- **`GET /incidents/{id}/alerts`** — Alerts for an incident. Params: `statuses[]` (`triggered`/`resolved`), `alert_key`, `sort_by`. Each alert's `body.details` / `body.cef_details` carry the originating monitoring system's payload.
- **`GET/PUT /incidents/{id}/alerts/{alert_id}`** — One alert. PUT to resolve or re-associate with a different incident.
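
A sketch of pulling the monitoring payload out of each alert. It assumes the list response wraps
results in an `alerts` array; `alert_payloads` is a hypothetical name, and preferring
`cef_details` over `details` is a choice made for this example.

```python
def alert_payloads(response):
    """Map alert ID to its originating payload (hypothetical helper)."""
    payloads = {}
    for alert in response.get("alerts", []):  # assumed envelope key
        body = alert.get("body") or {}
        # Fall back to details when cef_details is missing or empty.
        payloads[alert["id"]] = body.get("cef_details") or body.get("details")
    return payloads
```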

## Log entries

- **`GET /log_entries`** — All log entries account-wide. Params: `since`/`until`, `is_overview` (true = only high-level: trigger/escalate/resolve), `team_ids[]`, `include[]` (`incidents`/`services`/`channels`).
- **`GET /log_entries/{id}`** — One log entry.
- **`GET /incidents/{id}/log_entries`** — Log entries scoped to an incident, the paging/ack/resolve timeline. Params: `is_overview`, `include[]`.

There is no per-user log-entries endpoint — to see what a user did, list `/log_entries` over a time
window and filter on `.agent.id` client-side.
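
That client-side filter could look like the sketch below. `fetch_page` is a hypothetical callable
that performs `GET /log_entries` for a fixed window at a given `offset`; the `log_entries` and
`more` response keys are assumptions about the envelope.

```python
def entries_by_user(fetch_page, user_id):
    """Yield log entries whose agent is user_id (hypothetical helper)."""
    offset = 0
    while True:
        page = fetch_page(offset)
        entries = page.get("log_entries", [])  # assumed envelope key
        for entry in entries:
            # Guard against entries with a missing or null agent.
            if (entry.get("agent") or {}).get("id") == user_id:
                yield entry
        # Stop on the last page, or on an empty one to avoid looping forever.
        if not page.get("more") or not entries:
            return
        offset += len(entries)
```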

Log entry `type` values: `trigger_log_entry`, `acknowledge_log_entry`, `unacknowledge_log_entry`,
`assign_log_entry`, `escalate_log_entry`, `notify_log_entry`, `resolve_log_entry`,
`snooze_log_entry`, `annotate_log_entry`, `responder_request_log_entry`, `status_update_log_entry`.
`notify_log_entry` has `.channel.type` (`sms`/`phone`/`email`/`push_notification`).

## Services & integrations

- **`GET /services`** — List. Params: `query`, `team_ids[]`, `include[]` (`escalation_policies`/`teams`/`integrations`), `sort_by` (`name`/`name:desc`).
- **`GET/PUT/DELETE /services/{id}`** — One service.
- **`POST /services`** — Create. Body: `{"service":{"type":"service","name","description","escalation_policy":{...},"alert_creation":"create_alerts_and_incidents","incident_urgency_rule":{...},"auto_resolve_timeout","acknowledgement_timeout"}}`.
- **`POST /services/{id}/integrations`** — Create an integration (a routing key for monitoring systems). Body: `{"integration":{"type":"events_api_v2_inbound_integration","name"}}`. There is no list GET — read a service's integrations via `GET /services/{id}?include[]=integrations`.
- **`GET/PUT /services/{id}/integrations/{iid}`** — One integration. The integration's `integration_key` is the routing key for the Events API.
- **`GET /service_dependencies/business_services/{id}`** — Dependencies of a business service.
- **`GET /service_dependencies/technical_services/{id}`** — Dependencies of a technical service.
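
To go from a service to its Events API routing keys, a sketch like this reads the response of
`GET /services/{id}?include[]=integrations`. It assumes the response has a `service` wrapper and
that included integrations expose `type` and `integration_key`; `routing_keys` is a hypothetical
name.

```python
def routing_keys(response):
    """Return Events API v2 routing keys for a service (hypothetical helper)."""
    # Assumed shape: {"service": {"integrations": [{"type", "integration_key"}, ...]}}
    integrations = response["service"].get("integrations", [])
    return [
        item["integration_key"]
        for item in integrations
        if item.get("type") == "events_api_v2_inbound_integration"
        and item.get("integration_key")  # skip entries returned without a key
    ]
```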

## Escalation policies

- **`GET /escalation_policies`** — List. Params: `query`, `user_ids[]`, `team_ids[]`, `include[]` (`services`/`teams`/`targets`), `sort_by`.
- **`GET/PUT/DELETE /escalation_policies/{id}`** — One policy.
- **`POST /escalation_policies`** — Create. Body: `{"escalation_policy":{"type":"escalation_policy","name","num_loops":2,"escalation_rules":[{"escalation_delay_in_minutes":10,"targets":[{"id","type":"schedule_reference"|"user_reference"}]}]}}`.

`escalation_rules` are evaluated in order. All of a rule's `targets` are notified simultaneously;
if the incident is still unacknowledged after that rule's `escalation_delay_in_minutes`, the next
rule fires.
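
Because each delay runs before the next rule, a rule fires at the sum of all earlier delays. A
minimal sketch for a single pass with no acknowledgement (it ignores `num_loops`);
`escalation_timeline` and the IDs in the example are hypothetical.

```python
def escalation_timeline(rules):
    """Return (minute, target IDs) for one unacknowledged pass (hypothetical helper)."""
    timeline, elapsed = [], 0
    for rule in rules:
        # Every target in a rule is notified at the same moment.
        timeline.append((elapsed, [t["id"] for t in rule["targets"]]))
        elapsed += rule["escalation_delay_in_minutes"]
    return timeline


rules = [  # hypothetical IDs
    {"escalation_delay_in_minutes": 10,
     "targets": [{"id": "SCHED1", "type": "schedule_reference"}]},
    {"escalation_delay_in_minutes": 15,
     "targets": [{"id": "USER1", "type": "user_reference"}]},
]
print(escalation_timeline(rules))  # [(0, ['SCHED1']), (10, ['USER1'])]
```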

## Schedules & overrides

- **`GET /schedules`** — List. Params: `query`, `include[]` (`schedule_layers`).
- **`GET /schedules/{id}`** — One schedule. Params: `since`/`until` (ISO-8601) scope the rendered entries; `time_zone`. Response has `schedule_layers[]` (raw rotation config), `overrides_subschedule`, and `final_schedule` (what's actually in effect after overrides).
- **`POST /schedules`** — Create. Body: `{"schedule":{"type":"schedule","name","time_zone","schedule_layers":[{"start","rotation_virtual_start","rotation_turn_length_seconds":604800,"users":[{"user":{"id","type":"user_reference"}}]}]}}`.
- **`PUT/DELETE /schedules/{id}`** — Update / delete.
- **`GET/POST /schedules/{id}/overrides`** — Overrides. POST body: `{"overrides":[{"start","end","user":{"id","type":"user_reference"}}]}`. GET params: `since`/`until` (required), `editable`, `overflow`.
- **`DELETE /schedules/{id}/overrides/{oid}`** — Remove an override.
- **`GET /schedules/{id}/users`** — Users in the schedule. Params: `since`/`until`.
- **`POST /schedules/preview`** — Dry-run a schedule definition to see the rendered rotation without creating it.
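
A sketch of the `POST /schedules/{id}/overrides` body for covering a shift. `override_body` and the
user ID are hypothetical, and rejecting naive datetimes is a precaution added for this example.

```python
from datetime import datetime, timedelta, timezone


def override_body(user_id, start, hours):
    """Build a single-override POST body (hypothetical helper)."""
    if start.tzinfo is None:
        # An explicit offset keeps the ISO-8601 window unambiguous.
        raise ValueError("start must be timezone-aware")
    end = start + timedelta(hours=hours)
    return {"overrides": [{
        "start": start.isoformat(),
        "end": end.isoformat(),
        "user": {"id": user_id, "type": "user_reference"},
    }]}


# "USER1" is a hypothetical user ID.
body = override_body("USER1", datetime(2024, 1, 1, 9, tzinfo=timezone.utc), hours=8)
```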

## On-calls

- **`GET /oncalls`** — Current on-call assignments. Params: `time_zone`, `user_ids[]`, `escalation_policy_ids[]`, `schedule_ids[]`, `since`/`until`, `earliest` (only the next on-call per policy), `include[]` (`escalation_policies`/`users`/`schedules`), `limit`, `offset`. Each result has `user`, `schedule` (may be null for direct user targets), `escalation_policy`, `escalation_level`, `start`, `end`.
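
A sketch of grouping results by policy and level while tolerating a null `schedule`. It assumes an
`oncalls` envelope key and an `id` on each nested object; `group_oncalls` is a hypothetical name.

```python
from collections import defaultdict


def group_oncalls(response):
    """Map (policy ID, level) to (user ID, schedule ID) pairs (hypothetical helper)."""
    grouped = defaultdict(list)
    for oncall in response.get("oncalls", []):  # assumed envelope key
        key = (oncall["escalation_policy"]["id"], oncall["escalation_level"])
        # schedule is null when the rule targets the user directly.
        schedule_id = (oncall.get("schedule") or {}).get("id")
        grouped[key].append((oncall["user"]["id"], schedule_id))
    return dict(grouped)
```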

## Users & contact methods

- **`GET /users`** — List. Params: `query` (name/email), `team_ids[]`, `include[]` (`contact_methods`/`notification_rules`/`teams`/`subdomains`).
- **`GET/PUT/DELETE /users/{id}`** — One user.
- **`GET /users/me`** — Current user (user-token auth only).
- **`GET/POST /users/{id}/contact_methods`** — Phone/SMS/email/push.
- **`GET/POST /users/{id}/notification_rules`** — Ordered rules: after N min, notify via contact method X at urgency Y. This is the ground truth for "why didn't I get paged."
- **`GET /oncalls?user_ids[]={id}`** — When this user is on call. There is no `/users/{id}/oncalls` endpoint; filter `/oncalls` with `user_ids[]` and narrow further with `since`/`until` or `escalation_policy_ids[]`.
- **`GET/DELETE /users/{id}/sessions`** — Active browser/app sessions (admin).
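
For "why didn't I get paged," it can help to list the rules that apply at a given urgency in firing
order. In this sketch the `notification_rules`, `start_delay_in_minutes`, `urgency`, and
`contact_method` field names are assumptions about the response, and `paging_plan` is a
hypothetical name.

```python
def paging_plan(response, urgency):
    """Return (delay, contact method ID) pairs for one urgency (hypothetical helper)."""
    # Field names below are assumed; check them against a live response.
    rules = [r for r in response.get("notification_rules", []) if r.get("urgency") == urgency]
    rules.sort(key=lambda r: r["start_delay_in_minutes"])
    # An empty result means no rule matched this urgency.
    return [(r["start_delay_in_minutes"], r["contact_method"]["id"]) for r in rules]
```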

## Teams

- **`GET/POST /teams`** — List / create.
- **`GET/PUT/DELETE /teams/{id}`** — One team.
- **`GET /teams/{id}/members`** — Members with role.
- **`PUT/DELETE /teams/{id}/users/{uid}`** — Add / remove a user. PUT body: `{"role":"manager"|"responder"|"observer"}`.
- **`PUT/DELETE /teams/{id}/escalation_policies/{eid}`** — Associate / dissociate a policy.
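
A small sketch of the add-member call, validating the role before building the path and body;
`add_member_call` is a hypothetical name.

```python
TEAM_ROLES = {"manager", "responder", "observer"}


def add_member_call(team_id, user_id, role):
    """Return (method, path, body) for adding a user to a team (hypothetical helper)."""
    if role not in TEAM_ROLES:
        raise ValueError(f"role must be one of {sorted(TEAM_ROLES)}")
    return "PUT", f"/teams/{team_id}/users/{user_id}", {"role": role}
```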

## Priorities, tags, maintenance windows

- **`GET /priorities`** — Account priority levels (P1–P5). Use the returned `id` in incident priority references.
- **`GET/POST /tags`** — Account-wide tags.
- **`GET /{entity_type}/{id}/tags`** — Tags on a user/team/escalation_policy.
- **`GET/POST /maintenance_windows`** — Suppress incident creation for one or more services during a time window. POST body: `{"maintenance_window":{"type":"maintenance_window","start_time","end_time","description","services":[{"id","type":"service_reference"}]}}`.
- **`GET/PUT/DELETE /maintenance_windows/{id}`** — One window.
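
Incident bodies reference a priority by `id`, not by label, so a lookup step is needed. A minimal
sketch, assuming `GET /priorities` returns a `priorities` array whose items carry a `name` such as
`P1`; `priority_reference` is a hypothetical name.

```python
def priority_reference(response, name):
    """Resolve a label like "P1" to a priority reference (hypothetical helper)."""
    for priority in response.get("priorities", []):  # assumed envelope key
        if priority.get("name") == name:  # assumed label field
            return {"id": priority["id"], "type": "priority_reference"}
    raise LookupError(f"no priority named {name!r}")
```

The returned object goes in the `priority` field of an incident create or update body.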

## Business services & status dashboard

- **`GET/POST /business_services`** — Business-level services (stakeholder-facing groupings).
- **`GET/PUT/DELETE /business_services/{id}`** — One business service.
- **`GET /business_services/impacts`** — Current impact state for business services.
- **`GET /status_dashboards`** — Configured status dashboards.

## Analytics

Note: analytics endpoints are available on some plan tiers only.

- **`POST /analytics/metrics/incidents/all`** — Aggregate incident metrics (MTTA, MTTR, counts). Body: `{"filters":{"created_at_start","created_at_end","service_ids"},"aggregate_unit":"day"|"week"|"month","time_zone"}`.
- **`POST /analytics/metrics/incidents/services`** — Per-service breakdown. Same body shape.
- **`POST /analytics/metrics/incidents/escalation_policies`** — Per-policy breakdown.
- **`POST /analytics/raw/incidents`** — Per-incident rows with derived metrics. Cursor-paginated: pass the response's `last` value back as `starting_after` in the next request body.
- **`POST /analytics/metrics/responders/all`** — Responder workload metrics.
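
The cursor loop for `/analytics/raw/incidents` can be sketched as follows. `post` is a hypothetical
callable that sends a JSON body and returns the parsed response; the `data` and `more` response
keys are assumptions.

```python
def raw_incidents(post, filters):
    """Yield every row from /analytics/raw/incidents (hypothetical helper)."""
    body = {"filters": filters}
    while True:
        page = post("/analytics/raw/incidents", body)
        yield from page.get("data", [])  # assumed rows key
        # Stop when the response signals no more pages (assumed flag) or gives no cursor.
        if not page.get("more") or not page.get("last"):
            return
        # Feed the response's `last` value back as the next cursor.
        body = {**body, "starting_after": page["last"]}
```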

## Events API v2

Base URL: `https://events.pagerduty.com`. No `Authorization` header — the `routing_key` in the body
authenticates.

- **`POST /v2/enqueue`** — Trigger/acknowledge/resolve an alert. See body below. Returns `202` with `{"status":"success","message":"Event processed","dedup_key":"..."}`.
- **`POST /v2/change/enqueue`** — Submit a change event (deploys, config changes). Body: `{"routing_key","payload":{"summary","source","timestamp","custom_details"},"links":[{"href","text"}]}`.

`/v2/enqueue` body:

```json
{
  "routing_key": "<32-hex-char integration key>",
  "event_action": "trigger" | "acknowledge" | "resolve",
  "dedup_key": "<unique per incident — events with the same key group>",
  "payload": {
    "summary": "Brief text shown in PD UI",
    "source": "Hostname or system identifier",
    "severity": "critical" | "error" | "warning" | "info",
    "timestamp": "2024-01-01T00:00:00Z",
    "component": "database",
    "group": "prod-us-east",
    "class": "high_latency",
    "custom_details": {"arbitrary": "json"}
  },
  "images": [{"src": "https://...", "href": "https://...", "alt": "..."}],
  "links": [{"href": "https://...", "text": "Runbook"}],
  "client": "My Monitoring System",
  "client_url": "https://..."
}
```

For `acknowledge` / `resolve`, only `routing_key`, `event_action`, and `dedup_key` are required.
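
A minimal sketch of a trigger followed by a resolve that reuses the same `dedup_key`.
`enqueue_request` and the sample key, summary, and source values are hypothetical; the code builds
requests without sending them.

```python
import json
import urllib.request

ENQUEUE_URL = "https://events.pagerduty.com/v2/enqueue"


def enqueue_request(routing_key, action, dedup_key, payload=None):
    """Build (but do not send) an Events API v2 request (hypothetical helper)."""
    body = {"routing_key": routing_key, "event_action": action, "dedup_key": dedup_key}
    if payload is not None:
        body["payload"] = payload  # omitted for acknowledge / resolve
    # No Authorization header: the routing_key authenticates.
    return urllib.request.Request(
        ENQUEUE_URL,
        data=json.dumps(body).encode(),
        method="POST",
        headers={"Content-Type": "application/json"},
    )


# Hypothetical values; the shared dedup_key ties the resolve to the trigger.
trigger = enqueue_request(
    "ROUTING_KEY", "trigger", "db1-latency",
    {"summary": "High latency on db1", "source": "db1", "severity": "critical"},
)
resolve = enqueue_request("ROUTING_KEY", "resolve", "db1-latency")
```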

---

## Cross-cutting notes

`From:` header on mutations, `{"id","type":"<x>_reference"}` body wrappers, bracket array params
and curl `-g`, pagination/offset caps, rate limits, and the error envelope: see SKILL.md
(operation 5, plus the Pagination, Rate limits, and Error handling sections).

**Token types.** Read-only account tokens cannot mutate anything. User tokens inherit the user's
role — a Limited User can only see what their teams own. OAuth-scoped tokens specify scopes at
creation (e.g. `incidents.read`, `schedules.read`).
